Chapter 01

Foreword

The AI imperative for retail: what separates leaders from laggards

Retail leaders face intense pressure: razor-thin margins, customer experience expectations raised by Amazon and digital-native brands, and shoppers who demand both instant gratification and personalized service.

AI is already transforming retail operations, from reducing inventory carrying costs through better demand forecasting to increasing on-site conversion rates through personalized experiences. PwC reports that 88% of executives plan to increase AI investment in their teams this year, and that 53% of industries are increasing AI usage year over year.

Yet the path to AI transformation remains unclear for many retail leaders.

Technology stacks are fragmented across e-commerce platforms, point-of-sale systems, inventory management, CRM, and marketing automation. Seasonal demand volatility makes ROI difficult to predict. In customer service, automation competes with the "human touch." And talent that understands both retail operations and AI capabilities remains hard to find.

Working alongside retail leaders like Shopify, L'Oréal, and Lotte Homeshopping, Anthropic has developed a structured approach:

  1. Lay your foundation with stakeholder alignment and governance
  2. Launch strategic pilots designed for quick, impactful wins
  3. Scale what works while building organizational capability

This guide covers the essential elements of a successful transformation at each of these steps. After reading it, you'll know how to:

  • Identify high-impact use cases specific to retail, from customer service automation and content generation to demand forecasting and inventory optimization
  • Structure pilots that demonstrate value quickly while building organizational capability
  • Apply proven approaches for managing change, upskilling employees in AI, and driving adoption across diverse teams
Foreword - The enterprise AI transformation guide for retail | Claude by Anthropic