Step 2: Launch a pilot

Successful pilots in retail deliver quick wins while building organizational capability and demonstrating clear ROI. Choose projects that showcase AI's versatility across functions, start with applications that minimize risk while maximizing learning, and create momentum for enterprise-wide adoption.

Choosing your strategic pilots

AI transformation in retail begins with carefully selected pilot projects aligned to both business objectives and customer experience priorities. Identify where AI delivers the greatest impact while minimizing risk to brand reputation and customer satisfaction.

Unlike industries with long development cycles, retail demands fast results. And while consumer-facing AI experiences capture headlines, the fastest ROI often comes from operational workflows: demand forecasting, vendor management, compliance documentation, and inventory optimization. These "unglamorous" back-office use cases deliver measurable savings without customer-facing risk, and they build organizational capability and executive support before you expand to higher-visibility applications.

Here are three strategic pilot projects that deliver rapid value for retail organizations:

Demand forecasting and inventory optimization

Systems analyze sales patterns, seasonality, trends, and external factors to generate inventory recommendations: demand forecasting by SKU, store, and region; replenishment timing and quantities; markdown optimization; new product forecasting; and seasonal planning. Human buyers and planners review recommendations before action.
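
To make the replenishment piece concrete, here is a minimal sketch of a quantity recommendation for one SKU at one store. It uses a textbook order-up-to policy with safety stock as a stand-in for a real forecasting model, so it ignores seasonality, trends, and external factors. The function name, the lead time, the review period, the 95% service level, and the sales figures are all hypothetical.

```python
import math
from statistics import NormalDist, mean, stdev


def recommend_replenishment(weekly_sales, on_hand, on_order,
                            lead_time_weeks=2, review_weeks=1,
                            service_level=0.95):
    """Hypothetical order-up-to recommendation for one SKU at one store."""
    # Assumption: weekly demand is independent and roughly normal.
    avg_demand = mean(weekly_sales)
    demand_sd = stdev(weekly_sales)

    # Stock must last until the next order is placed and delivered.
    horizon = lead_time_weeks + review_weeks

    # Safety stock grows with the square root of the horizon.
    z = NormalDist().inv_cdf(service_level)
    safety_stock = z * demand_sd * math.sqrt(horizon)

    order_up_to = math.ceil(avg_demand * horizon + safety_stock)
    order_qty = max(0, order_up_to - on_hand - on_order)

    # The result is only a recommendation; a buyer or planner acts on it.
    return {"order_up_to": order_up_to, "order_qty": order_qty,
            "status": "pending_review"}


# Made-up sales history, for illustration only.
rec = recommend_replenishment([90, 110, 100, 100], on_hand=150, on_order=50)
print(rec)
```

The function returns a record marked for review instead of placing an order, which keeps the human sign-off inside the workflow.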

This pilot builds operational confidence because AI augments existing forecasting processes rather than replacing them, recommendations can be validated against historical performance, and implementation can start with a single category or region.
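
One simple way to validate against history is to score the AI forecast and the existing forecast on the same past weeks. The sketch below assumes weighted absolute percentage error (WAPE) and bias as the yardsticks; the choice of metrics, the function names, and the numbers are illustrative assumptions.

```python
def wape(actual, forecast):
    """Total absolute error divided by total actual sales (lower is better)."""
    if len(actual) != len(forecast):
        raise ValueError("series must cover the same periods")
    return sum(abs(a - f) for a, f in zip(actual, forecast)) / sum(actual)


def bias(actual, forecast):
    """Positive means over-forecasting (excess stock), negative means under."""
    return (sum(forecast) - sum(actual)) / sum(actual)


# Made-up units per week for a single pilot category.
actual = [100, 120, 80, 100]
forecasts = {
    "existing": [110, 100, 90, 90],
    "ai": [104, 114, 84, 98],
}

for name, forecast in forecasts.items():
    print(f"{name}: WAPE={wape(actual, forecast):.3f}, "
          f"bias={bias(actual, forecast):+.3f}")
```

The comparison is only fair if the scored weeks were held out when the model was built.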

Value: Organizations reduce stockouts (recovering sales that would otherwise be lost) and excess inventory (fewer markdowns) while improving forecast accuracy. Category managers shift from manual number-crunching to strategic assortment decisions. Margins improve as more inventory sells at full price.

AI-powered customer service and support

Virtual assistants handle routine customer inquiries: order tracking and status, product information and sizing guidance, store locations and inventory availability, return policies and initiation, account management, and gift card inquiries. Complex issues route to human agents.
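
The split between routine and complex inquiries can be sketched as an allowlist. This assumes some upstream classifier (not shown) supplies an intent label and a confidence score; the intent names and the 0.8 threshold are hypothetical.

```python
# Hypothetical labels mirroring the routine inquiry types in the pilot scope.
ROUTINE_INTENTS = {
    "order_status", "product_info", "sizing", "store_location",
    "inventory_availability", "returns", "account", "gift_card",
}


def route(intent, confidence, asked_for_human=False, threshold=0.8):
    """Return who should handle the inquiry: 'assistant' or 'human'."""
    # A customer's request for a person always wins.
    if asked_for_human:
        return "human"
    # Only known routine intents with high enough confidence stay automated.
    if intent in ROUTINE_INTENTS and confidence >= threshold:
        return "assistant"
    # Anything unrecognized or uncertain falls through to an agent.
    return "human"


print(route("order_status", 0.93))     # assistant
print(route("billing_dispute", 0.99))  # human
print(route("sizing", 0.55))           # human
```

An allowlist fails safe: a new kind of question goes to a person until the team deliberately adds it to the assistant's scope.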

This pilot builds operational confidence because it handles informational queries without touching transactions, inventory, or pricing systems—and customers choose to engage rather than having channels replaced.

Value: Customer service teams reduce call volume for routine inquiries while providing 24/7 availability and instant responses. Representatives focus on complex, high-value interactions. Systems scale during Black Friday and holiday peaks without adding temporary headcount.

AI-powered content generation and marketing optimization

Systems generate and optimize content at scale: product descriptions for e-commerce catalogs, category landing pages optimized for SEO, email marketing campaigns and subject line variations, social media posts, and product variant descriptions (every color/size combination). Human review occurs before publishing.
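
As a rough sketch of variant generation with a review gate, the example below creates one draft per color/size combination and releases only approved drafts. The `generate` callable is a placeholder for whatever model you use; the class, function names, and product are hypothetical.

```python
from dataclasses import dataclass
from itertools import product


@dataclass
class Draft:
    color: str
    size: str
    text: str
    approved: bool = False  # every draft starts unapproved


def draft_variants(name, colors, sizes, generate):
    """Create one draft for each color/size combination."""
    return [Draft(color, size, generate(name, color, size))
            for color, size in product(colors, sizes)]


def publishable(drafts):
    """Return only the drafts a human reviewer has approved."""
    return [draft for draft in drafts if draft.approved]


def stub_generate(name, color, size):
    # Placeholder: a template standing in for a real model call.
    return f"{name} in {color}, size {size}."


drafts = draft_variants("Linen shirt", ["navy", "white"], ["S", "M", "L"],
                        stub_generate)
drafts[0].approved = True  # simulates a reviewer signing off on one draft
print(len(drafts), len(publishable(drafts)))  # 6 1
```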

This pilot builds operational confidence because all content requires approval before going live, quality can be A/B tested against human baselines, and you can start with low-stakes categories before touching hero products or brand campaigns.
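
One common way to read such an A/B test is a two-proportion z-test on conversion rates. This is a minimal sketch, assuming visitors are randomly assigned and samples are large; the function name and traffic figures are made up.

```python
import math
from statistics import NormalDist


def ab_test(conv_a, n_a, conv_b, n_b):
    """Pooled two-proportion z-test; returns (rate difference, two-sided p)."""
    rate_a, rate_b = conv_a / n_a, conv_b / n_b
    # Pooled rate under the null hypothesis that both versions convert equally.
    pooled = (conv_a + conv_b) / (n_a + n_b)
    std_err = math.sqrt(pooled * (1 - pooled) * (1 / n_a + 1 / n_b))
    z = (rate_b - rate_a) / std_err
    p_value = 2 * (1 - NormalDist().cdf(abs(z)))
    return rate_b - rate_a, p_value


# Hypothetical data: A is human-written copy, B is AI-drafted copy.
diff, p_value = ab_test(500, 10_000, 560, 10_000)
print(f"difference={diff:.4f}, p={p_value:.3f}")
```

With these invented numbers, a move from 5.0% to 5.6% still falls just short of the conventional 0.05 cutoff, which is a good reason to fix the sample size before the test starts.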

Value: Content teams produce descriptions faster while maintaining a consistent brand voice across thousands of SKUs. Creative resources shift from repetitive catalog work to strategic campaigns. Time-to-market shrinks for new product launches.

Aligning on clear success metrics

Before launching any pilot, establish concrete success metrics that stakeholders understand and accept. These metrics typically span multiple dimensions:

  • Adoption metrics: Daily active users, feature utilization rates, session frequency across departments
  • Efficiency measures: Time savings (product description writing, forecasting spreadsheets), productivity improvements (inquiries handled per hour)
  • Quality metrics: Product information accuracy against a 95% target, customer service satisfaction that matches or exceeds human agents, brand voice consistency ratings
  • Customer impact metrics: Conversion rate improvements from better content, reduced cart abandonment from faster service, higher customer satisfaction scores, increased repeat purchase rates
  • Revenue and margin impact: Sales lift from personalization, reduced markdowns from better inventory management, improved gross margins, increased average order value, higher customer lifetime value
  • Satisfaction scores: Net Promoter Scores (NPS), task difficulty ratings, willingness to recommend tools to colleagues
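
Agreeing on a metric also means agreeing on its formula. The sketch below pins down three from the list above: NPS follows its standard definition, while the utilization and accuracy formulas, the function names, and the sample data are assumptions for illustration.

```python
def nps(scores):
    """Percent promoters (9-10) minus percent detractors (0-6)."""
    promoters = sum(score >= 9 for score in scores)
    detractors = sum(score <= 6 for score in scores)
    return 100 * (promoters - detractors) / len(scores)


def utilization(feature_users, active_users):
    """Assumed definition: share of active users who used the feature."""
    return len(feature_users & active_users) / len(active_users)


def accuracy(audit_results):
    """Assumed definition: share of audited listings with no factual error."""
    return sum(audit_results) / len(audit_results)


# Made-up pilot data.
survey = [10, 9, 9, 8, 7, 6, 10, 3, 9, 8]
audit = [True] * 48 + [False] * 2

print(nps(survey))                                    # 30.0
print(utilization({"a", "b"}, {"a", "b", "c", "d"}))  # 0.5
print(accuracy(audit) >= 0.95)                        # True
```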

Track these metrics weekly to catch issues early, review them monthly to identify trends, and adjust your approach based on data rather than assumptions. This cadence creates accountability while building confidence in your AI initiatives.
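
The two review rhythms can run off the same data. This minimal sketch flags individual weeks that miss a target and averages four-week blocks as a stand-in for months; the function names, the block length, and the weekly values are hypothetical.

```python
from statistics import mean


def weekly_misses(values, target):
    """Return the 1-based week numbers where the metric fell below target."""
    return [week for week, value in enumerate(values, start=1) if value < target]


def monthly_trend(values, weeks_per_month=4):
    """Average each complete block of weeks; a partial block is skipped."""
    # Assumption: weeks have similar sample sizes, so a plain mean is fair.
    full = len(values) - len(values) % weeks_per_month
    return [mean(values[i:i + weeks_per_month])
            for i in range(0, full, weeks_per_month)]


# Made-up weekly product information accuracy.
weekly = [0.96, 0.97, 0.94, 0.96, 0.95, 0.96, 0.97, 0.98]
print(weekly_misses(weekly, target=0.95))  # [3]
print(monthly_trend(weekly))
```

In this invented series, week 3 misses the target even though both monthly averages clear it, so the weekly check catches what the monthly view smooths over.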

Showcase cross-functional potential

Design pilots that reveal possibilities beyond their immediate scope. When marketers see merchandising's success with demand forecasting, they begin imagining campaign performance prediction and trend analysis. When e-commerce demonstrates chatbot efficiency, store operations teams picture AI-assisted clienteling tools and virtual stylists. When content teams showcase product description generation, visual merchandising envisions AI-assisted image tagging and search optimization.

Create structured opportunities for teams to learn from one another so insights spread quickly across the organization, such as a monthly "AI Showcase" where pilot teams present their projects. These sessions should include:

  • Live demonstrations of AI capabilities in customer interactions or merchandising processes
  • Before-and-after comparisons of productivity or conversion metrics
  • Open discussion about brand consistency, customer privacy, and quality control approaches discovered during implementation

Conduct pilot post-mortems

Once each pilot concludes, examine what unfolded and why.

Look at the quantitative results, but also gather qualitative insights: moments when users discovered unexpected benefits, friction points that emerged in practice, and workarounds teams invented when the technology didn't quite fit their workflow.

On the technical side, probe system reliability, integration challenges, data quality surprises, and infrastructure needs that became apparent only under real-world conditions. Understanding user adoption requires detective work. Why did some teams embrace the technology while others quietly resisted? What practical barriers emerged?

Document these learnings systematically. They become the foundation for scaling successful pilots.