7 min read

Building AI-first retail operations: real-world examples from Shopify, L'Oréal, and Lotte Homeshopping

Moving from isolated pilots to AI-native operations requires redesigning entire workflows around AI capabilities rather than implementing point solutions. Organizations that achieve breakthrough results in one function use those wins to drive adoption across the enterprise.

The examples below show how retail and e-commerce organizations use Claude to transform several business functions at once.

Merchant enablement and platform productivity: from setup to scale

Retail organizations achieve dramatic gains when they rebuild core workflows around AI. An e-commerce platform (Shopify), a global beauty company (L'Oréal), and a home shopping operator (Lotte Homeshopping) each show what that looks like in practice.

Empowering millions of merchants worldwide: Shopify

Shopify, the global e-commerce platform powering millions of merchants, deployed Claude to transform how businesses build and grow online stores, giving every merchant access to expert guidance previously available only to enterprises with dedicated teams.

The challenge: helping every merchant succeed, regardless of experience

Running an online business requires expertise across marketing, analytics, inventory management, and customer engagement. Small merchants and first-time entrepreneurs often lack the resources to hire dedicated specialists, which makes both the first sale and ongoing growth harder to achieve. Meanwhile, Shopify's internal teams needed faster ways to build tools without being bottlenecked by limited engineering resources.

The solution: AI-powered merchant assistance and internal productivity

After evaluating multiple AI providers, Shopify selected Claude for its reasoning capabilities and for its balance of latency and quality, which is critical for real-time merchant interactions. Claude powers Sidekick, Shopify's AI assistant, which gives merchants conversational commerce guidance.

When a merchant asks a question in natural language, Claude turns the request into actionable insight, for example by converting it into a ShopifyQL query that would previously have required technical expertise to write. The assistant also guides new merchants through setup, helps optimize listings, and surfaces growth opportunities from business data.
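
One possible shape for the question-to-query step is sketched here; it is not Shopify's implementation. The model proposes a structured plan, and ordinary code validates that plan before rendering a query. The schema, the function names, the JSON plan format, and the canned model reply are all hypothetical, and the output is only ShopifyQL-style text whose exact syntax is an assumption to check against the official reference.

```python
import json
from typing import Callable

# Hypothetical schema: table, metric, and dimension names are illustrative.
SCHEMA = {
    "sales": {
        "metrics": ["total_sales", "orders"],
        "dimensions": ["product_title", "month"],
    }
}


def question_to_query(question: str, ask_model: Callable[[str], str]) -> str:
    """Ask a model for a query plan, validate it, and render the query text."""
    prompt = (
        f"Schema: {json.dumps(SCHEMA)}\n"
        "Reply with JSON keys: table, metric, group_by, days.\n"
        f"Question: {question}"
    )
    plan = json.loads(ask_model(prompt))

    # Reject any name the model produced that is not in the schema.
    table = SCHEMA.get(plan["table"])
    if table is None:
        raise ValueError(f"unknown table: {plan['table']}")
    if plan["metric"] not in table["metrics"]:
        raise ValueError(f"unknown metric: {plan['metric']}")
    if plan["group_by"] not in table["dimensions"]:
        raise ValueError(f"unknown dimension: {plan['group_by']}")
    days = int(plan["days"])
    if not 1 <= days <= 365:  # assumed limit on the lookback window
        raise ValueError(f"days out of range: {days}")

    # Assumed ShopifyQL-style clause order.
    return (
        f"FROM {plan['table']} SHOW {plan['metric']} "
        f"GROUP BY {plan['group_by']} SINCE -{days}d"
    )


def fake_model(prompt: str) -> str:
    """Hypothetical stand-in for a real model call; always returns one plan."""
    return json.dumps(
        {"table": "sales", "metric": "total_sales",
         "group_by": "product_title", "days": 30}
    )


print(question_to_query("How did each product sell last month?", fake_model))
# FROM sales SHOW total_sales GROUP BY product_title SINCE -30d
```

Having the model fill in a plan instead of writing free-form query text means an invented metric name fails loudly rather than producing a misleading report.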

Internally, Claude lets teams across Shopify build their own tools without waiting for engineering support, extending development capabilities beyond the engineering organization.

Results and impact:

  • Merchants reach their first sale in days rather than weeks
  • Analytics insights are accessible without technical expertise
  • Employees across departments build sophisticated internal applications in minutes

Enterprise analytics transformation: L'Oréal

L'Oréal, the world's largest cosmetics and beauty company, operates in over 150 countries with 37+ international brands. It deployed Claude to transform how 44,000 employees access and analyze business data, positioning the company as a Beauty Tech leader.

The challenge: democratizing data access across a global workforce

With operations spanning skincare, haircare, makeup, and fragrance across global markets, L'Oréal's teams needed support for complex financial and analytical tasks. The traditional approach required building a custom dashboard for each ad hoc question, a bottleneck that slowed decision-making. The company needed AI capable of math, coding, and SQL generation, with the accuracy required to earn user trust.

The solution: multi-agent orchestration with Claude at the core

L'Oréal selected Claude after rigorous automated evaluations in which it outperformed the alternatives across multiple use cases, particularly complex analytical tasks. Claude serves as the main orchestrator of 15+ specialized agents that work together to turn user questions into insights and visualizations.

When an employee asks a question in natural language, Claude coordinates semantic API agents, data retrieval systems, and specialized agents for calculations, product master data, and geography master data. This architecture reduces the risk of inaccurate answers by routing each type of query to a purpose-built agent, while Claude manages the overall workflow and synthesizes the results.
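
A minimal sketch of this orchestration pattern, not L'Oréal's actual system: a planner (the role Claude plays) picks a sequence of specialized agents, and each agent adds its result to a shared state. The agent names, the plan format, the canned planner, and every data value are hypothetical, and only four agents stand in for the 15+ described in the text.

```python
from typing import Callable

# Hypothetical master data and sales rows, made up for illustration.
PRODUCTS = {"mascara": ["P1", "P2"], "shampoo": ["P3"]}
REGIONS = {"Europe": ["FR", "DE"], "Asia": ["JP"]}
SALES = [
    {"product": "P1", "country": "FR", "revenue": 120},
    {"product": "P2", "country": "DE", "revenue": 80},
    {"product": "P1", "country": "JP", "revenue": 300},
    {"product": "P3", "country": "FR", "revenue": 50},
]


def product_agent(state: dict) -> dict:
    """Resolve a product category to product IDs."""
    return {"product_ids": PRODUCTS[state["category"]]}


def geography_agent(state: dict) -> dict:
    """Resolve a region name to country codes."""
    return {"country_codes": REGIONS[state["region"]]}


def retrieval_agent(state: dict) -> dict:
    """Fetch the rows matching the resolved products and countries."""
    rows = [r for r in SALES
            if r["product"] in state["product_ids"]
            and r["country"] in state["country_codes"]]
    return {"rows": rows}


def calculation_agent(state: dict) -> dict:
    """Do the arithmetic in code rather than in generated text."""
    return {"total": sum(r["revenue"] for r in state["rows"])}


AGENTS = {
    "product": product_agent,
    "geography": geography_agent,
    "retrieval": retrieval_agent,
    "calculation": calculation_agent,
}


def orchestrate(question: str, planner: Callable[[str], dict]) -> dict:
    """Run the planned agents in order, passing shared state between them."""
    plan = planner(question)
    state = dict(plan["params"])
    for step in plan["steps"]:
        if step not in AGENTS:
            raise ValueError(f"unknown agent: {step}")
        state.update(AGENTS[step](state))
    return state


def fake_planner(question: str) -> dict:
    """Hypothetical stand-in for the model that plans the workflow."""
    return {
        "params": {"category": "mascara", "region": "Europe"},
        "steps": ["product", "geography", "retrieval", "calculation"],
    }


result = orchestrate("What was mascara revenue in Europe?", fake_planner)
print(result["total"])  # 200
```

In this arrangement the planner never has to recall which products belong to a category or add numbers itself, which is where routing to purpose-built agents can help accuracy.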

The system lets employees query L'Oréal's Beauty Tech Data Platform in natural language while it manages user identity and access controls.
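
One common way to combine natural-language access with access controls is to check permissions in code after the question has been interpreted and before any data is read. The sketch below assumes country-level entitlements and uses SQLite as a stand-in for the data platform; the user IDs, table, values, and function name are hypothetical and do not describe L'Oréal's setup.

```python
import sqlite3

# Hypothetical entitlements; a real system would read these from an identity service.
ENTITLEMENTS = {"analyst_fr": {"FR"}, "analyst_eu": {"FR", "DE"}}


def revenue_for(conn: sqlite3.Connection, user_id: str, countries: list) -> int:
    """Return total revenue for the requested countries if the user may see them."""
    denied = set(countries) - ENTITLEMENTS.get(user_id, set())
    if denied:
        raise PermissionError(f"{user_id} cannot access: {sorted(denied)}")

    # Bind values as parameters so model-derived input is never spliced into SQL.
    placeholders = ", ".join("?" for _ in countries)
    sql = f"SELECT COALESCE(SUM(revenue), 0) FROM sales WHERE country IN ({placeholders})"
    return conn.execute(sql, countries).fetchone()[0]


# Made-up rows in an in-memory database.
conn = sqlite3.connect(":memory:")
conn.execute("CREATE TABLE sales (country TEXT, revenue INTEGER)")
conn.executemany("INSERT INTO sales VALUES (?, ?)",
                 [("FR", 120), ("DE", 80), ("JP", 300)])

print(revenue_for(conn, "analyst_eu", ["FR", "DE"]))  # 200
```

Because the check runs outside the model, rephrasing a question cannot widen what a user is allowed to see.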

Results and impact:

  • 99.9% accuracy on conversational analytics applications (up from 90%)
  • 44,000 monthly users generating 2.5 million messages per month
  • 15,000 daily unique users across the internal AI platform
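
A rough calculation puts these figures in perspective. It assumes the two accuracy numbers were measured on comparable workloads and that the message count covers the same 44,000 users; the symbol e (error rate) is introduced here for illustration.

$$
e_{\text{before}} = 1 - 0.90 = 0.10, \qquad e_{\text{after}} = 1 - 0.999 = 0.001, \qquad \frac{e_{\text{before}}}{e_{\text{after}}} = 100
$$

$$
\frac{2{,}500{,}000 \text{ messages}}{44{,}000 \text{ users}} \approx 57 \text{ messages per user per month}
$$

Under those assumptions, a gain of about 10 percentage points in accuracy corresponds to roughly 100 times fewer wrong answers: about 1 in 1,000 instead of 1 in 10.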

Streamlining retail operations and partner relationships: Lotte Homeshopping

Lotte Homeshopping, a major Korean home shopping operator, deployed Claude to transform its quality assurance (QA) processes and partner support, showing how AI can accelerate product launches while improving relationships across the supply chain.

The challenge: communication bottlenecks delaying product launches

Home shopping operations require rigorous quality assurance across thousands of products from diverse partner suppliers. Communication bottlenecks between QA teams and product partners delayed launches. Verifying test reports, documentation, and regulatory compliance (including KC certification for the Korean market) was also time-consuming and further slowed time-to-market.

The solution: 24/7 AI-powered partner support

Lotte Homeshopping deployed Moni, an AI assistant powered by Claude through Sendbird, to support partner suppliers around the clock. The system handles QA inquiries, validates test documentation, and guides partners through regulatory requirements, giving consistent responses across all interactions.
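
To make the documentation check concrete, here is a minimal sketch, assuming a model has already extracted fields from each uploaded file. It is not how Moni is built: the categories, document types, fields, status names, and rules are hypothetical and should not be read as actual KC certification requirements.

```python
from dataclasses import dataclass
from datetime import date
from typing import Optional

# Hypothetical checklist; real requirements depend on the product and regulation.
REQUIRED_DOCS = {
    "electrical": ["test_report", "kc_certificate"],
    "apparel": ["test_report"],
}


@dataclass
class Document:
    """Fields assumed to be extracted from a partner's uploaded file."""
    kind: str
    model_name: str
    expires_on: Optional[date] = None


def review_submission(category: str, model_name: str,
                      docs: list, today: date) -> tuple:
    """Return a status and a list of issues the partner can act on."""
    required = REQUIRED_DOCS.get(category)
    if required is None:
        # No checklist for this category, so hand off to a human reviewer.
        return "escalate", [f"no checklist for category: {category}"]

    by_kind = {doc.kind: doc for doc in docs}
    issues = []
    for kind in required:
        doc = by_kind.get(kind)
        if doc is None:
            issues.append(f"missing {kind}")
        elif doc.model_name != model_name:
            issues.append(f"{kind} covers {doc.model_name}, not {model_name}")
        elif doc.expires_on is not None and doc.expires_on < today:
            issues.append(f"{kind} expired on {doc.expires_on.isoformat()}")

    return ("needs_revision" if issues else "ready_for_qa"), issues


status, issues = review_submission(
    "electrical", "FAN-200",
    [Document("test_report", "FAN-100")],
    today=date(2025, 1, 15),
)
print(status, issues)
# needs_revision ['test_report covers FAN-100, not FAN-200', 'missing kc_certificate']
```

A fixed checklist gives every partner the same answer for the same submission, and cases it does not cover go to the QA team instead of receiving a guess.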

Rather than waiting for business hours or navigating complex internal processes, partners receive immediate help with compliance questions and documentation requirements. The system's accuracy and judgment meet the rigorous standards QA demands, and partners of all sizes get access to enterprise-grade guidance.

Results and impact:

  • 30-40% reduction in QA delays
  • Shorter product launch timelines across categories
  • 24/7 partner support with higher satisfaction scores