4 min read

Step 3: Scale impact

Moving from successful pilots to enterprise-wide transformation requires three things: structured training programs that build genuine AI capability; centers of excellence that include domain experts from merchandising, marketing, and operations; and governance that scales with adoption while protecting brand consistency and customer privacy.

Transform pilots into a launchpad for AI upskilling

Scaling a pilot's success requires building deep AI capability in every role across your retail organization.

Different audiences need different learning journeys:

  • Executive leadership (Chief Executive Officer, Chief Financial Officer, Chief Marketing Officer, Chief Operating Officer, Chief Merchandising Officer): Focus on strategic decision-making, including evaluating AI vendors, understanding competitive implications, assessing ROI in retail-specific terms (conversion rates, customer lifetime value, inventory efficiency, operational cost reduction), and balancing innovation with brand integrity.
  • Middle management (category managers, digital marketing leads, store directors, customer service managers): Bridge strategy and execution by identifying high-value use cases in their domains, driving adoption while maintaining quality standards, measuring impact, and providing feedback to improve AI accuracy.
  • Frontline teams (store associates, customer service reps, content creators): Master AI as a daily tool by using AI-powered product information and inventory lookup, partnering with chatbots to handle routine inquiries, generating on-brand content, and recognizing when technology enhances human judgment and when it replaces it.
  • Power users and champions: Complete deep technical training in advanced features and prompt engineering techniques for retail use cases, and serve as resources for their colleagues.

Don't overlook the power of experiential learning. Hackathons inject energy into what could otherwise feel like mandatory training: when teams compete to solve real business problems with AI, learning happens organically. Peer mentorship programs pair experienced users with beginners, building skills while creating support networks. Certification programs validate competency and, when tied to promotion decisions, signal organizational commitment.

Establish centers of excellence

Create specialized teams, or centers of excellence, dedicated to sustaining and expanding AI capabilities. These centers develop implementation best practices that keep approaches consistent and knowledge shared across functions, provide technical support and troubleshooting when users encounter challenges, and systematically experiment with new use cases.

Give each center of excellence clear accountability and cross-functional representation to prevent siloed thinking. Include technical architects who understand system integration and data flows; domain experts from each major function, who translate business needs into AI opportunities; and data scientists who optimize model performance and identify emerging capabilities.