Your retail AI roadmap starts today
4 min readSuccessful transformation begins with an accurate assessment of your current capabilities and a clear understanding of the path forward.
Organizational readiness assessment
Before launching your first pilots, evaluate honestly where your organization stands. Use this matrix to score each of the eight dimensions from 1 to 6, then add the scores (for a total between 8 and 48) to determine your transformation path:
| Dimension | Building foundation (1-2) | Growing capability (3-4) | Transformation ready (5-6) | Your score (1-6) |
|---|---|---|---|---|
| Executive commitment | AI viewed as IT project | CEO interested; competing priorities | CEO championing; multi-year commitment | -- |
| Customer data infrastructure | Fragmented across POS, e-commerce, loyalty; no unified view | CDP implemented; basic segmentation | Real-time unified profiles; privacy controls automated | -- |
| Omnichannel integration | Channels operate independently | Shared inventory visibility; some data flows | Seamless customer experience across all touchpoints | -- |
| Merchandising and planning systems | Spreadsheet-driven; tribal knowledge | Centralized planning tools; historical analytics | AI-augmented demand forecasting; automated replenishment | -- |
| Peak season resilience | Systems strain during holidays; manual scaling | Some cloud infrastructure; planned capacity | Auto-scaling; proven Black Friday/Cyber Monday performance | -- |
| Brand and content governance | No style guides; inconsistent voice | Guidelines exist; manual review processes | Automated brand compliance; AI trained on voice | -- |
| Vendor and partner ecosystem | Limited integrations; manual data exchange | Key partners connected; some API access | Open ecosystem; real-time supplier coordination | -- |
| Store technology readiness | Legacy POS; limited connectivity | Modern POS; basic store analytics | Connected stores; real-time inventory; associate tools | -- |
Scoring guide
- 32-48 points (High Readiness): Launch a comprehensive transformation with parallel pilots across customer experience, merchandising, and operations.
- 16-31 points (Moderate Readiness): Begin with 2-3 strategic pilots in content generation or customer service while modernizing data infrastructure.
- 8-15 points (Building Readiness): Secure executive sponsorship and unify customer data before launching a single controlled pilot.
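
If several teams complete the assessment, a short script can keep the scoring consistent. The following is a minimal sketch that totals the eight scores and maps the total to a readiness band. The dimension names and point ranges come from the matrix and scoring guide above. The function name `assess_readiness`, the sample scores, and the idea of flagging dimensions scored 1-2 as gaps are illustrative assumptions, not part of the guide.

```python
# The eight dimensions from the readiness matrix, each scored from 1 to 6.
DIMENSIONS = (
    "Executive commitment",
    "Customer data infrastructure",
    "Omnichannel integration",
    "Merchandising and planning systems",
    "Peak season resilience",
    "Brand and content governance",
    "Vendor and partner ecosystem",
    "Store technology readiness",
)

# Minimum total for each band in the scoring guide, highest band first.
BANDS = (
    (32, "High Readiness"),
    (16, "Moderate Readiness"),
    (8, "Building Readiness"),
)


def assess_readiness(scores):
    """Hypothetical helper: return (total, band, gaps) for one assessment."""
    if set(scores) != set(DIMENSIONS):
        raise ValueError("provide exactly one score per dimension")
    for name, score in scores.items():
        if score not in range(1, 7):
            raise ValueError(f"{name}: score must be between 1 and 6")

    total = sum(scores.values())
    # Pick the first (highest) band whose minimum the total reaches.
    band = next(label for minimum, label in BANDS if total >= minimum)
    # Assumption: dimensions still in "Building foundation" (1-2) count as gaps.
    gaps = [name for name in DIMENSIONS if scores[name] <= 2]
    return total, band, gaps


# Hypothetical scores, listed in the same order as DIMENSIONS.
sample = dict(zip(DIMENSIONS, (5, 2, 3, 4, 4, 3, 3, 2)))
total, band, gaps = assess_readiness(sample)
print(total, band)  # 26 Moderate Readiness
print(gaps)  # ['Customer data infrastructure', 'Store technology readiness']
```

The gap list is included because a total can hide a weak dimension: seven scores of 5 and a single score of 1 add up to 36, which still falls in the High Readiness band.
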
The vision: What AI-first retail looks like
Six months from now, your retail organization could look different. Picture customer service handling peak holiday volumes without adding temporary staff, category managers making buying decisions informed by AI-powered demand forecasts that account for thousands of variables, or marketing teams generating personalized content for hundreds of customer segments and lifting conversion rates with better-targeted messaging.
AI-first retailers deliver hyper-personalized shopping experiences that feel like having a personal stylist, even in mass-market contexts. They can identify trends before competitors do, improving the odds of getting the right products to the right stores weeks earlier. They avoid the "out of stock" frustrations that drive customers elsewhere. They deliver more consistent, high-quality service across every channel and touchpoint. And they make data-driven decisions in real time rather than relying on last week's reports.
The question isn't whether AI will transform retail. It's whether your organization will lead that transformation or follow competitors who moved first.
Ready to begin your AI transformation?
Be among the first retailers to partner with Anthropic in building the future of retail. Join organizations like Shopify, L'Oréal, and Lotte Homeshopping, which are already moving from pilot to production with Claude.
Start your journey today
- Contact Anthropic's Sales team to discuss your specific retail use cases and implementation strategy
- Access Claude through our API, web interface, or Claude for Work to begin piloting with your teams
- Review our enterprise documentation and safety guidelines at platform.claude.com/doc and our Trust Center
- Explore Claude Code to accelerate development of e-commerce features and integrations